# Custom False Positive Filtering Instructions

The Claude Code Security Reviewer Action supports custom false positive filtering instructions, so you can tailor the security analysis to your environment and requirements.

## Overview

By default, this static application security testing (SAST) action applies a built-in set of exclusions and criteria to filter out false positives. However, security requirements, technology stacks, and threat models differ between organizations. The `false-positive-filtering-instructions` input lets you point the action at a file containing your own criteria.

## Usage

1. Create a text file containing your custom filtering instructions (e.g., `.github/false-positive-filtering.txt`).
2. Pass its path to the action in your workflow:

```yaml
- uses: anthropics/claude-code-security-review@main
  with:
    false-positive-filtering-instructions: .github/false-positive-filtering.txt
```
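
For context, here is a minimal sketch of a complete workflow built around that step. It assumes the path is resolved relative to the checked-out repository, so the checkout runs first. The trigger, permissions, job name, `claude-api-key` input, and `CLAUDE_API_KEY` secret name are assumptions not specified on this page; check them against the action's own input list.

```yaml
name: Security Review

on:
  pull_request: # Assumption: run on pull requests

permissions:
  contents: read
  pull-requests: write # Assumption: only needed if results are posted to the PR

jobs:
  security-review: # Hypothetical job name
    runs-on: ubuntu-latest
    steps:
      # Check out the repository so the instructions file is in the workspace
      - uses: actions/checkout@v4

      # Fail the job if the file is missing or empty
      - name: Verify filtering instructions exist
        run: test -s .github/false-positive-filtering.txt

      - uses: anthropics/claude-code-security-review@main
        with:
          # Assumption: input and secret names; confirm them for your setup
          claude-api-key: ${{ secrets.CLAUDE_API_KEY }}
          false-positive-filtering-instructions: .github/false-positive-filtering.txt
```

The `test -s` step is optional. It turns a mistyped path into a visible failure before the review starts.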

## File Format

The file should contain plain text with three main sections:

### 1. HARD EXCLUSIONS
Patterns that should be automatically excluded from findings.

### 2. SIGNAL QUALITY CRITERIA
Questions for assessing whether a finding represents a real vulnerability.

### 3. PRECEDENTS
Specific guidance for common security patterns in your environment.
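
A minimal sketch of a file with all three sections might look like this. The section names come from this page, while the heading punctuation, the numbering, and every entry are illustrative assumptions rather than required syntax or the action's defaults.

```text
NOTE: Hypothetical entries for illustration. Replace them and delete this line.

HARD EXCLUSIONS:
1. Denial-of-service findings based only on CPU or memory exhaustion.
2. Findings in files used only by the test suite.

SIGNAL QUALITY CRITERIA:
1. Can untrusted input actually reach the flagged code?
2. Is there a concrete attack path with a specific impact?

PRECEDENTS:
1. AWS Cognito handles all authentication, so missing custom login logic is expected.
2. Logging request IDs is acceptable; logging tokens or passwords is a valid finding.
```

As a rule of thumb, use exclusions for findings you never want reported, criteria for judging borderline findings, and precedents for facts about your environment.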

## Example

See [examples/custom-false-positive-filtering.txt](../examples/custom-false-positive-filtering.txt) for a complete example tailored to a modern cloud-native application.

## Default Instructions

If no custom file is provided, the action uses default instructions tuned to work well for most applications.

## Best Practices

1. **Start with defaults**: Begin with the default instructions and adjust them based on the false positives you encounter
2. **Be specific**: Include details about your security architecture (e.g., "We use AWS Cognito for all authentication")
3. **Document assumptions**: Explain why each pattern is excluded (e.g., "k8s resource limits prevent DoS")
4. **Use version control**: Track changes to your filtering instructions alongside your code
5. **Get team review**: Have your security team review and approve the filtering instructions
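
One way to combine the version control and team review practices is a GitHub `CODEOWNERS` rule. This is a sketch, not something the action requires; `@example-org/security-team` is a hypothetical team name, and the path assumes the file location suggested under Usage.

```text
# .github/CODEOWNERS
# Request review from the security team whenever the filtering instructions change.
# @example-org/security-team is a hypothetical placeholder; use your own team.
/.github/false-positive-filtering.txt @example-org/security-team
```

On its own, this rule only requests a review. To block merges until the team approves, also require code owner review in the branch protection settings.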

## Common Customizations

- **Technology-specific exclusions**: Exclude findings that don't apply to your tech stack
- **Infrastructure assumptions**: Document security controls enforced at the infrastructure level
- **Compliance requirements**: Adjust the criteria to match your compliance obligations
- **Development practices**: Describe the security practices and tooling your team already uses
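
The sketch below shows one possible entry for each kind of customization and the section it could go in. The technologies and controls named here are assumptions made for illustration; include an entry only if it is true for your environment.

```text
NOTE: Hypothetical entries for illustration. Replace them and delete this line.

HARD EXCLUSIONS:
1. (Technology) Buffer overflow findings in services written in memory-safe languages without native extensions.
2. (Infrastructure) Missing rate limiting in handlers, because the API gateway enforces it for every route.

SIGNAL QUALITY CRITERIA:
1. (Compliance) Could the finding expose payment card data or other regulated data?

PRECEDENTS:
1. (Development) A separate dependency scanner runs in CI, so outdated packages are tracked there.
```

Stating the reason next to each exclusion makes it easier to spot entries that become stale when the underlying control changes.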