# Custom Security Scan Instructions

The Claude Code Security Reviewer Action supports custom security scan instructions, which let you add organization-specific vulnerability categories to the security audit.

## Overview

The default security scan covers common vulnerability categories such as SQL injection, XSS, and authentication issues. However, organizations often have additional security concerns that depend on their:
- Technology stack (GraphQL, gRPC, specific cloud providers)
- Compliance requirements (GDPR, HIPAA, PCI DSS)
- Industry-specific vulnerabilities (financial services, healthcare)
- Custom frameworks and libraries

The `custom-security-scan-instructions` input extends the set of security categories Claude checks so that the scan covers concerns like these.

## Usage

1. Create a text file containing your custom security categories (e.g., `.github/custom-security-categories.txt`)
2. Reference it in your workflow:

```yaml
- uses: anthropics/claude-code-security-review@main
  with:
    # Path to the categories file created in step 1
    custom-security-scan-instructions: .github/custom-security-categories.txt
```
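
The path in the workflow has to match the file from step 1, so it can help to check it before pushing. This is a minimal sketch, assuming the path is relative to the repository root and written as a single-line value; `missing_instruction_files` is a hypothetical helper, not part of the action, and it uses a regular expression rather than a full YAML parser.

```python
import re
import tempfile
from pathlib import Path

# Assumption: the value is on the same line as the key, optionally quoted,
# and contains no spaces.
INPUT_RE = re.compile(
    r"""^[ \t]*custom-security-scan-instructions:[ \t]*["']?([^"'\s#]+)""",
    re.MULTILINE,
)


def missing_instruction_files(workflow_text: str, repo_root: Path) -> list[str]:
    """Hypothetical helper: return referenced paths that are not files under repo_root."""
    return [
        path
        for path in INPUT_RE.findall(workflow_text)
        if not (repo_root / path).is_file()  # assumption: relative to the repo root
    ]


workflow = """\
- uses: anthropics/claude-code-security-review@main
  with:
    custom-security-scan-instructions: .github/custom-security-categories.txt
"""

# An empty temporary directory stands in for a repository missing the file.
with tempfile.TemporaryDirectory() as tmp:
    print(missing_instruction_files(workflow, Path(tmp)))
    # ['.github/custom-security-categories.txt']
```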

## File Format

The file should list additional security categories in the same format as the default categories. Each category should:
- Start with a descriptive bold header ending in a colon (`**Category Name:**`)
- List the specific vulnerabilities or patterns to check for, one per bullet
- Use clear, actionable descriptions

### Example Structure
```
**Category Name:**
- Specific vulnerability or pattern to check
- Another specific issue to look for
- Detailed description of what constitutes this vulnerability

**Another Category:**
- More specific checks
- Additional patterns to identify
```
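
The structure above is regular enough to lint locally. The following is a minimal sketch, assuming every non-blank line is either a `**Header:**` or a single-line `- ` bullet; `parse_categories` is a hypothetical helper, and its strictness is an assumption rather than something the action is documented to enforce.

```python
import re

HEADER_RE = re.compile(r"^\*\*(.+?):\*\*$")  # e.g. **Category Name:**
ITEM_RE = re.compile(r"^- (.+)$")            # e.g. - Specific check


def parse_categories(text: str) -> dict[str, list[str]]:
    """Hypothetical linter: map each category name to its list of checks."""
    categories: dict[str, list[str]] = {}
    current = None
    for number, raw in enumerate(text.splitlines(), start=1):
        line = raw.strip()
        if not line:
            continue  # blank lines only separate categories
        if header := HEADER_RE.match(line):
            current = header.group(1)
            categories.setdefault(current, [])
        elif (item := ITEM_RE.match(line)) and current is not None:
            categories[current].append(item.group(1))
        else:
            # Assumption: stray text, or a bullet before any header, is a mistake.
            raise ValueError(f"line {number}: unexpected text: {line!r}")

    empty = [name for name, checks in categories.items() if not checks]
    if empty:
        raise ValueError(f"categories with no checks: {empty}")
    return categories


sample = """\
**Category Name:**
- Specific vulnerability or pattern to check

**Another Category:**
- More specific checks
- Additional patterns to identify
"""

print({name: len(checks) for name, checks in parse_categories(sample).items()})
# {'Category Name': 1, 'Another Category': 2}
```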

## Examples

### Industry-Specific Example
See [examples/organization-specific-scan-instructions.txt](../examples/custom-security-scan-instructions.txt) for an example set of instructions that customize Claude Code to look for industry-specific security weaknesses including:
- Compliance checks (GDPR, HIPAA, PCI DSS)
- Financial services security
- E-commerce specific issues

## How It Works

Your custom instructions are inserted into the security audit prompt after the default "Data Exposure" category. As a result:
1. All default categories are still checked
2. Your custom categories extend (not replace) the default scan
3. The same HIGH/MEDIUM/LOW severity guidelines apply
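
The ordering described above can be sketched as simple string assembly. This illustrates the behavior and is not the action's actual code: `build_audit_prompt` and the category bodies are placeholders.

```python
# Default category names as listed on this page, with "Data Exposure" last.
DEFAULT_CATEGORIES = [
    "Input Validation",
    "Authentication & Authorization",
    "Crypto & Secrets Management",
    "Injection & Code Execution",
    "Data Exposure",
]


def build_audit_prompt(custom_instructions: str = "") -> str:
    """Hypothetical helper: defaults first, then custom text."""
    # Placeholder bodies stand in for the default checks.
    sections = [f"**{name}:**\n- (default checks)" for name in DEFAULT_CATEGORIES]
    if custom_instructions.strip():
        # Added after "Data Exposure"; no default section is removed.
        sections.append(custom_instructions.strip())
    return "\n\n".join(sections)


prompt = build_audit_prompt("**Payment Processing:**\n- Refund process bypass")
print(prompt.index("**Data Exposure:**") < prompt.index("**Payment Processing:**"))
# True
```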

## Best Practices

1. **Be Specific**: Provide clear descriptions of what constitutes each vulnerability
2. **Include Context**: Explain why something is a vulnerability in your environment
3. **Provide Examples**: Where possible, describe specific attack scenarios
4. **Avoid Duplicates**: Review the [default categories](#default-categories-reference) and omit anything they already cover
5. **Keep It Focused**: Only add categories relevant to your codebase

## Default Categories Reference

The default scan already includes:
- Input Validation (SQL injection, command injection, XXE, etc.)
- Authentication & Authorization
- Crypto & Secrets Management
- Injection & Code Execution
- Data Exposure

Your custom categories should complement these, not duplicate them.
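
One rough way to spot overlap is a keyword search over your categories file. This is a minimal sketch, assuming the terms named on this page approximate what the default scan covers; `DEFAULT_TERMS` and `possible_overlaps` are hypothetical, and the term list is not exhaustive.

```python
import re

# Assumption: terms taken from this page, not from the action's real prompt.
DEFAULT_TERMS = [
    "input validation", "sql injection", "command injection", "xxe", "xss",
    "authentication", "authorization", "crypto", "secrets management",
    "code execution", "data exposure",
]


def possible_overlaps(text: str) -> list[tuple[str, list[str]]]:
    """Hypothetical helper: return (line, matched terms) for lines naming a default term."""
    hits = []
    for raw in text.splitlines():
        line = raw.strip()
        # Whole-word, case-insensitive match, so "crypto" skips "cryptocurrency".
        matched = [
            term
            for term in DEFAULT_TERMS
            if re.search(rf"\b{re.escape(term)}\b", line, re.IGNORECASE)
        ]
        if matched:
            hits.append((line, matched))
    return hits


sample = """\
- SQL injection in report filters
- Field-level authorization bypass
- Currency conversion manipulation
"""

for line, terms in possible_overlaps(sample):
    print(terms, line)
# ['sql injection'] - SQL injection in report filters
# ['authorization'] - Field-level authorization bypass
```

Treat matches as prompts for review, not as errors. The second hit is a technology-specific check that narrows a default category and is usually worth keeping.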

## Tips for Writing Effective Categories

1. **Technology-Specific**: Add checks for the technologies in your stack
   ```
   **GraphQL Security:**
   - Query depth attacks allowing unbounded recursion
   - Field-level authorization bypass
   - Introspection data leakage in production
   ```

2. **Compliance-Focused**: Add regulatory requirements
   ```
   **GDPR Compliance:**
   - Personal data processing without consent mechanisms
   - Missing data retention limits
   - Lack of data portability APIs
   ```

3. **Business Logic**: Add domain-specific vulnerabilities
   ```
   **Payment Processing:**
   - Transaction replay vulnerabilities
   - Currency conversion manipulation
   - Refund process bypass
   ```
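
All three kinds of category can live in the same file, separated by blank lines. As a minimal sketch, assuming you would rather keep the categories as data and generate the file, the hypothetical `render_categories` helper below produces text in the expected format from a subset of the checks above.

```python
def render_categories(categories: dict[str, list[str]]) -> str:
    """Hypothetical helper: format categories as bold headers with bullet lists."""
    blocks = []
    for name, checks in categories.items():
        lines = [f"**{name}:**"] + [f"- {check}" for check in checks]
        blocks.append("\n".join(lines))
    # Blank line between categories, single trailing newline.
    return "\n\n".join(blocks) + "\n"


categories = {
    "GraphQL Security": ["Field-level authorization bypass"],
    "GDPR Compliance": ["Missing data retention limits"],
    "Payment Processing": ["Transaction replay vulnerabilities", "Refund process bypass"],
}

print(render_categories(categories), end="")
```

Redirect the script's output to the path your workflow references, such as `.github/custom-security-categories.txt`.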